# Design Notes

Context for people maintaining or extending this workshop repo. If you're *attending* the workshop, you don't need to read this — start with `./workshop check` and the [README](./README.md).

---

## What this repo is for

Hands-on workshop materials for the [Claude Agent SDK](https://github.com/anthropics/claude-agent-sdk-python). Two parts:

1. **Guided demo** (`01-guided-demo/`): A single agent with three boolean toggles. Attendees flip one switch at a time and re-run, watching the agent get progressively more capable at the same task. Teaches the SDK primitives by showing, not telling.

2. **Breakouts** (`02-breakouts/`): Pre-built tool and sub-agent libraries that attendees assemble into agents for their chosen use case. Teaches composition and prompt engineering.

The target audience is technical leaders (VP/Director level) who are familiar with LLMs and comfortable in a terminal but may not have written production code recently. Both parts are designed so **attendees never write code**: they flip switches, pick from lists, and write prompts.

---

## Design principles

### Progressive, not disconnected

The guided demo uses **one cohesive task** (company briefing) across all four stages. You ask the same question at each stage and watch the answer get better. This is more visceral than four unrelated toy demos — attendees *feel* each capability land.

### No building, only assembling

Every capability is pre-built. Attendees make decisions (which toggle, which tool category, what prompt) but never write `@tool` decorators or `AgentDefinition` objects themselves during the session. They *read* those in the source, but the active loop is flip→run→observe, not write→debug.

### Local mock data only

Every tool is backed by static JSON in the repo. No external APIs, no third-party keys, no network dependencies beyond the Claude API itself. This eliminates the #1 cause of workshop derailment ("half the room is still setting up their Salesforce credentials").

In production you'd swap the mock implementations for real integrations, and the `@tool` contract (name, input schema, return shape) stays the same. The workshop teaches the pattern; the data is scaffolding.
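
A minimal sketch of that swap, keeping the data source separate from the handler the model calls. `make_handler`, `mock_lookup`, and the sample record are hypothetical, not the repo's actual code. The `@tool` decorator is left off so the snippet runs without the SDK; the return value follows the SDK's `{"content": [...]}` tool-result shape.

```python
import asyncio
import json
from typing import Any, Callable, Optional

# Hypothetical fictional record, standing in for a static JSON file.
MOCK_JSON = '{"c-1": {"name": "Example Freight", "sector": "logistics"}}'


def mock_lookup(company_id: str) -> Optional[dict]:
    """Workshop backend: read from static JSON."""
    return json.loads(MOCK_JSON).get(company_id)


def make_handler(lookup: Callable[[str], Optional[dict]]):
    """Hypothetical helper: wrap any backend in the same tool contract."""

    async def get_company(args: dict[str, Any]) -> dict[str, Any]:
        record = lookup(args["company_id"])
        text = json.dumps(record) if record else "No match found."
        return {"content": [{"type": "text", "text": text}]}

    return get_company


if __name__ == "__main__":
    handler = make_handler(mock_lookup)
    print(asyncio.run(handler({"company_id": "c-1"})))
```

Going to production would mean passing a lookup that calls a real API instead of `mock_lookup`. The handler's input and output don't change, so the agent's prompt doesn't have to either.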

### Under 2 minutes to first output

Clone → `pip install` → `cp .env.example .env` + paste key → `./workshop demo` → see output. The `./workshop check` script exists to catch setup issues (wrong Python version, missing key, edited `.env.example` instead of `.env`) *before* the timed exercises begin.
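
A rough sketch of how those three checks could fit together, not the actual `./workshop check` source. The function names, the messages, the 3.10 minimum, and the idea that `.env.example` ships with an empty key are all assumptions.

```python
import sys
from pathlib import Path

MIN_PYTHON = (3, 10)  # assumption: adjust to what the repo requires


def read_key(path: Path) -> str:
    """Return the ANTHROPIC_API_KEY value in an env file, or '' if absent."""
    if not path.is_file():
        return ""
    for line in path.read_text(encoding="utf-8").splitlines():
        name, _, value = line.partition("=")
        if name.strip() == "ANTHROPIC_API_KEY":
            return value.strip()
    return ""


def check(root: Path, version: tuple = sys.version_info[:2]) -> list[str]:
    """Hypothetical preflight: collect every setup problem in one pass."""
    problems = []
    if version < MIN_PYTHON:
        problems.append("Python version is too old")
    if not read_key(root / ".env"):
        # Assumption: .env.example ships with an empty value, so a key
        # found there means the attendee edited the wrong file.
        if read_key(root / ".env.example"):
            problems.append("Key is in .env.example, not .env")
        else:
            problems.append("ANTHROPIC_API_KEY is missing")
    return problems


if __name__ == "__main__":
    for problem in check(Path(".")):
        print(problem)
```

Reporting every problem at once, rather than stopping at the first, saves attendees a fix-and-rerun round trip.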

### Symmetrical structure

All breakouts have the same shape (`config.py` + `run.py` + `README.md` + `data/`) and use the same `_shared/` runner. Learn one and you can facilitate any room.
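
Because the shape is fixed, it can be checked mechanically. A minimal sketch, assuming that directories starting with `_` (like `_shared/`) aren't breakouts; `missing_parts` and `audit` are hypothetical helpers, not part of the repo.

```python
from pathlib import Path

REQUIRED_FILES = ("config.py", "run.py", "README.md")
REQUIRED_DIRS = ("data",)


def missing_parts(breakout: Path) -> list[str]:
    """Hypothetical helper: list what a breakout lacks from the standard shape."""
    missing = [f for f in REQUIRED_FILES if not (breakout / f).is_file()]
    missing += [d + "/" for d in REQUIRED_DIRS if not (breakout / d).is_dir()]
    return missing


def audit(root: Path) -> dict[str, list[str]]:
    """Map each incomplete breakout under root to its missing parts."""
    report = {}
    for child in sorted(root.iterdir()):
        # Assumption: underscore-prefixed directories are not breakouts.
        if child.is_dir() and not child.name.startswith("_"):
            missing = missing_parts(child)
            if missing:
                report[child.name] = missing
    return report
```

Calling `audit(Path("02-breakouts"))` would return an empty dict when every breakout matches the shape.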

---

## Key pedagogical moments

### `build_options()` is the lesson

`01-guided-demo/agent.py:build_options()` is the teaching centerpiece. It has four blocks — one per toggle — and each block shows exactly which `ClaudeAgentOptions` field gets populated when that capability is enabled.

The explicit goal: an attendee reads that function top to bottom and walks away knowing the full API surface. Everything else in the repo supports getting them to that moment.
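
A minimal sketch of the block-per-capability pattern, not the repo's actual function. The toggles mirror `ENABLE_TOOLS`, `ENABLE_SUBAGENTS`, and `ENABLE_MEMORY`. It returns a plain dict keyed by `ClaudeAgentOptions` field names, with string placeholders where real SDK objects would go, so it runs without the SDK installed.

```python
from typing import Any


def build_options(
    enable_tools: bool, enable_subagents: bool, enable_memory: bool
) -> dict[str, Any]:
    """Each block populates its own option fields."""
    # Baseline: a system prompt and no custom tools.
    options: dict[str, Any] = {
        "system_prompt": "You write company briefings.",
        "allowed_tools": [],
    }

    # Tools: register a server and allow one of its tools by name.
    if enable_tools:
        options["mcp_servers"] = {"research": "server-placeholder"}
        options["allowed_tools"].append("mcp__research__get_company_financials")

    # Sub-agents: the placeholder stands in for an AgentDefinition.
    if enable_subagents:
        options["agents"] = {"researcher": "agent-placeholder"}
        options["allowed_tools"].append("Task")

    # Memory: the placeholder stands in for a hook matcher.
    # The persistence tool is left out of this sketch.
    if enable_memory:
        options["hooks"] = {"UserPromptSubmit": ["hook-placeholder"]}

    return options


if __name__ == "__main__":
    # Four stages: all toggles off, then one more switched on each time.
    for stage in range(4):
        toggles = [i < stage for i in range(3)]
        print(stage, sorted(build_options(*toggles)))
```

Keeping each block self-contained is what makes the toggle-to-field mapping readable at a glance.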

### The comparison tables

Two distinctions confuse people new to the SDK:

1. **Main agent vs. sub-agent** — "Who defines it, who invokes it, whose context window" table in GUIDE.md Stage 2
2. **Tool vs. hook** — "Who triggers it, is the model aware, what's it for" table in GUIDE.md Stage 3

These tables appear in the guide, in the FAQ, and in CHEATSHEET.md. Repetition is intentional.
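
The "who triggers it" part of tool vs. hook can be sketched as a toy dispatcher. This is not the SDK's implementation or its hook signature; every name and the refund limit are hypothetical.

```python
from typing import Optional


def issue_refund(args: dict) -> str:
    """Hypothetical tool: runs only when the model asks for it by name."""
    return f"refunded {args['amount']}"


def block_large_refunds(tool_name: str, args: dict) -> Optional[str]:
    """Hypothetical hook: returns a denial message, or None to allow."""
    if tool_name == "issue_refund" and args["amount"] > 100:  # made-up limit
        return "denied: needs human approval"
    return None


TOOLS = {"issue_refund": issue_refund}
PRE_TOOL_HOOKS = [block_large_refunds]


def dispatch(tool_name: str, args: dict) -> str:
    """The model supplies tool_name and args; the runtime runs the hooks."""
    for hook in PRE_TOOL_HOOKS:
        denial = hook(tool_name, args)
        if denial is not None:
            return denial
    return TOOLS[tool_name](args)
```

The model picks an entry from `TOOLS`; it never picks from `PRE_TOOL_HOOKS`, which run before every call whether it asked for them or not.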

### The edge-case scenarios

Several breakouts have a deliberately tricky case that rewards careful prompting:

- **customer-support / T-1050:** Customer says "duplicate charge, refund me." The account is past due, so both charges are legitimate (catch-up + current). Lazy prompt → bad refund. Verify-before-acting prompt → correct explanation.
- **account-intelligence / A-2201:** Account looks healthy on usage metrics but their executive sponsor just left. The churn-signals KB flags this. Lazy prompt → "easy renewal." Thorough prompt → "find a new champion first."
- **sre-agent / checkout incident:** Deploy at 11:42 → error spike at 12:03 → runbook RB-001 covers it. The evidence trail leads to an answer; the question is whether the prompt gets the agent to *commit* to it or hedge.

These exist because "make the agent give *an* answer" is trivial — the interesting work is "make the agent give the *right* answer when the obvious move is wrong."
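
The T-1050 trap can be sketched as two checks that disagree on the same data. In the workshop the prompt drives this reasoning, not code; the field names and values here are made up for illustration and are not the ticket's real mock data.

```python
from collections import Counter

# Made-up charges: same amount, different billing periods.
CHARGES = [
    {"amount": 99, "period": "previous"},  # catch-up charge
    {"amount": 99, "period": "current"},   # regular charge
]


def lazy_is_duplicate(charges: list[dict]) -> bool:
    """The obvious move: any repeated amount counts as a duplicate."""
    counts = Counter(c["amount"] for c in charges)
    return any(n > 1 for n in counts.values())


def verified_is_duplicate(charges: list[dict]) -> bool:
    """Verify first: only a repeated amount in the same period counts."""
    counts = Counter((c["amount"], c["period"]) for c in charges)
    return any(n > 1 for n in counts.values())


if __name__ == "__main__":
    print(lazy_is_duplicate(CHARGES))      # True: bad refund
    print(verified_is_duplicate(CHARGES))  # False: correct explanation
```

An edge case works when the mock data contains the deciding fact (here, `period`) but only a careful agent goes looking for it.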

---

## Why the guided demo and breakouts share code patterns but not code

`01-guided-demo/agent.py:build_options()` and `02-breakouts/_shared/agent_base.py:_build_options()` are intentionally the same pattern implemented twice.

The guided demo's version is *readable* — minimal abstraction, every toggle inline, comments everywhere. It's meant to be read.

The breakouts' version is *generalizable* — takes any config module, validates it, translates categories to tool names. It's meant to be used.

If we unified them, either the teaching version would get cluttered with generality, or the breakout version would get cluttered with workshop-specific comments. Two implementations of one pattern is the right trade-off for a teaching repo.
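
A minimal sketch of the "validate, then translate categories to tool names" step on the breakout side. `resolve_allowed_tools` is a hypothetical helper, not the contents of `agent_base.py`, and string placeholders stand in for the server objects; full tool names follow `mcp__<category>__<tool>`.

```python
from types import SimpleNamespace

# Layout: category -> (server, full tool names it exposes).
TOOL_CATALOG = {
    "knowledge": (
        "server-placeholder",
        [
            "mcp__knowledge__search_knowledge_base",
            "mcp__knowledge__read_document",
        ],
    ),
    "memory": (
        "server-placeholder",
        ["mcp__memory__save_memory", "mcp__memory__list_memories"],
    ),
}


def resolve_allowed_tools(config) -> list[str]:
    """Hypothetical helper: validate a config, then expand its categories."""
    unknown = [c for c in config.TOOL_CATEGORIES if c not in TOOL_CATALOG]
    if unknown:
        raise ValueError(
            f"Unknown categories {unknown}; pick from {sorted(TOOL_CATALOG)}"
        )
    return [
        name
        for c in config.TOOL_CATEGORIES
        for name in TOOL_CATALOG[c][1]
    ]


if __name__ == "__main__":
    # SimpleNamespace stands in for an imported config.py module.
    print(resolve_allowed_tools(SimpleNamespace(TOOL_CATEGORIES=["knowledge"])))
```

This indirection is the kind of generality that helps a shared runner and would distract from the teaching version.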

---

## Adding a new breakout

1. Copy `extend/_template/` to `02-breakouts/your-name/`
2. Write mock data JSON matching the shapes in `freeform/data/README.md`
3. Fill in `config.py` with a starting `TOOL_CATEGORIES`, `SUBAGENTS`, and `SYSTEM_PROMPT`
4. Design an edge case — a scenario where the obvious move is wrong
5. Write the README with the scenario, test prompts, and "what to tinker with"
6. Add the breakout to the table in `02-breakouts/README.md`
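
A sketch of what the `config.py` from step 3 might look like. The three variable names come from the steps above; the first two are lists of strings, and the prompt text is hypothetical.

```python
# Category names; use keys that exist in TOOL_CATALOG.
TOOL_CATEGORIES = ["support", "knowledge"]

# Sub-agent name; use one from the shared sub-agent library.
SUBAGENTS = ["researcher"]

# Deliberately thin starting prompt, leaving attendees room to improve it.
SYSTEM_PROMPT = """\
You are a support agent. Use the available tools to resolve the ticket.
"""
```

A starting prompt that works but is intentionally imperfect gives attendees something concrete to fix.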

See `extend/add-a-breakout.md` for the detailed walkthrough.

---

## Adding a new tool category

Edit `02-breakouts/_shared/tool_library.py`:

1. Define `@tool`-decorated async functions
2. Bundle them: `my_server = create_sdk_mcp_server(name="...", tools=[...])`
3. Add an entry for the category to the `TOOL_CATALOG` dict at the bottom of the file
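
The steps above can be sketched as follows. `tool` and `create_sdk_mcp_server` come from `claude_agent_sdk`; the `billing` category, `get_invoice`, the sample data, and `register` are hypothetical. The SDK import is deferred so the handler can be exercised on its own.

```python
import asyncio
import json
from typing import Any

INVOICES = {"inv-1": {"status": "paid"}}  # made-up mock data


# Step 1: an async handler that returns a tool-result dict.
async def get_invoice(args: dict[str, Any]) -> dict[str, Any]:
    record = INVOICES.get(args["invoice_id"], {})
    return {"content": [{"type": "text", "text": json.dumps(record)}]}


def register(catalog: dict[str, Any]) -> None:
    """Hypothetical helper covering the SDK-dependent steps."""
    from claude_agent_sdk import create_sdk_mcp_server, tool

    # Calling tool(...) directly is equivalent to using @tool(...) above.
    invoice_tool = tool(
        "get_invoice", "Look up an invoice by ID", {"invoice_id": str}
    )(get_invoice)

    # Step 2: bundle the tools into an in-process server.
    my_server = create_sdk_mcp_server(name="billing", tools=[invoice_tool])

    # Step 3: add a catalog entry: (server, full tool names).
    catalog["billing"] = (my_server, ["mcp__billing__get_invoice"])


if __name__ == "__main__":
    print(asyncio.run(get_invoice({"invoice_id": "inv-1"})))
```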

See `extend/add-a-tool.md` for the detailed walkthrough.

---

## Repo hygiene

- All companies, people, and services in mock data are **fictional**
- No external API keys beyond `ANTHROPIC_API_KEY`
- `.gitignore` covers `.env`, `memory_store.json`, `__pycache__/`
- Every tool category's data files are optional: a missing file returns empty results instead of crashing
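
A minimal sketch of the optional-data-file rule. `load_records` is a hypothetical name, not necessarily what `tool_library.py` uses.

```python
import json
from pathlib import Path


def load_records(path: Path):
    """Hypothetical loader: a missing file yields an empty list."""
    try:
        return json.loads(path.read_text(encoding="utf-8"))
    except FileNotFoundError:
        return []
```

Catching only `FileNotFoundError` means malformed JSON still fails loudly, so a typo in mock data isn't mistaken for "no results."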
