# Agent SDK Workshop

Hands-on workshop materials for building production agents with the [Claude Agent SDK](https://github.com/anthropics/claude-agent-sdk-python).

**No coding required.** You flip switches, pick from component lists, and write prompts. The SDK does the rest.

---

## Quick start

```bash
# 1. Clone and enter
git clone <repo-url> agent-sdk-workshop
cd agent-sdk-workshop

# 2. Install (Python 3.10+)
pip install -r requirements.txt

# 3. Set your API key
cp .env.example .env
#   (on Windows cmd: copy .env.example .env)
# → edit .env and paste your key after ANTHROPIC_API_KEY=

# 4. Verify everything works
./workshop check
#   (on Windows: python workshop check)

# 5. Run the first exercise
./workshop demo
```

---

## Structure

```
01-guided-demo/    One agent, four stages. Flip switches in config.py, re-run, watch it improve.
02-breakouts/      Pick a use case. Assemble an agent from pre-built tools and sub-agents.
extend/            Finished early? Recipes for adding your own tools, sub-agents, and breakouts.
docs/              Cheat sheet, FAQ, troubleshooting.
```

---

## The `./workshop` command

One entry point for everything:

| Command | What it does |
|---|---|
| `./workshop check` | Verify your setup before starting (Python version, API key, SDK) |
| `./workshop demo` | Run the guided demo agent |
| `./workshop demo --show-prompt` | See the full context the SDK is sending to the model |
| `./workshop breakout` | List available breakouts |
| `./workshop breakout <name>` | Run a specific breakout |
| `./workshop reset` | Clear all memory files (fresh start) |

On Windows, replace `./workshop` with `python workshop`, e.g. `python workshop check`.
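
If you want to script these commands across platforms, here is a minimal sketch of that rule. The `workshop_argv` helper is hypothetical (it is not part of the repo), and it assumes you run from the repo root with `python` on your `PATH`.

```python
import sys


# Hypothetical helper, not shipped with the workshop.
def workshop_argv(*args: str, platform: str = sys.platform) -> list[str]:
    """Build the argument list for a workshop command on the given platform."""
    # Windows goes through the interpreter; other platforms run the script directly.
    launcher = ["python", "workshop"] if platform == "win32" else ["./workshop"]
    return [*launcher, *args]


print(workshop_argv("breakout", "sre-agent", platform="linux"))
# ['./workshop', 'breakout', 'sre-agent']
print(workshop_argv("check", platform="win32"))
# ['python', 'workshop', 'check']
```

The returned list can be passed straight to `subprocess.run`, which avoids shell quoting.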

---

## Part 1 — Guided demo

**One agent. One task. Four runs.** Between runs, flip one switch in `config.py` and watch the agent get better at the same job.

| Stage | Toggle | SDK primitive | What it unlocks |
|---|---|---|---|
| 0 | *(all off)* | `system_prompt` | Chat only: no tools, no state |
| 1 | `ENABLE_TOOLS` | `@tool` + `mcp_servers` | Agent can look things up |
| 2 | `ENABLE_SUBAGENTS` | `AgentDefinition` + `Task` tool | Agent delegates to specialists |
| 3 | `ENABLE_MEMORY` | `hooks` + a persistence tool | Agent remembers across restarts |
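
As a rough mental model, the table can be sketched as code. The toggle and primitive names come from the table; treating the toggles as plain booleans that stay on once flipped is an assumption, and `active_primitives` is a hypothetical helper, not something in the repo.

```python
# Assumption: config.py stores the toggles as plain booleans,
# and earlier stages stay on. These values correspond to stage 2.
ENABLE_TOOLS = True
ENABLE_SUBAGENTS = True
ENABLE_MEMORY = False


# Hypothetical helper, for illustration only.
def active_primitives(tools: bool, subagents: bool, memory: bool) -> list[str]:
    """List the SDK primitives in play for a given set of toggles."""
    primitives = ["system_prompt"]  # stage 0: always present
    if tools:
        primitives += ["@tool", "mcp_servers"]  # stage 1
    if subagents:
        primitives += ["AgentDefinition", "Task"]  # stage 2
    if memory:
        primitives += ["hooks", "persistence tool"]  # stage 3
    return primitives


print(active_primitives(ENABLE_TOOLS, ENABLE_SUBAGENTS, ENABLE_MEMORY))
# ['system_prompt', '@tool', 'mcp_servers', 'AgentDefinition', 'Task']
```

Because only one switch changes per run, any difference in capability traces back to a single row of the table.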

→ Open [`01-guided-demo/GUIDE.md`](./01-guided-demo/GUIDE.md) for the stage-by-stage walkthrough.

---

## Part 2 — Breakouts

**Pick a use case. Assemble an agent.** You get a library of 19 pre-built tools (in 6 categories) and 6 sub-agents. In each breakout's `config.py`, you choose which ones to enable and write the system prompt.

| Breakout | Scenario |
|---|---|
| `00-warmup` | Same briefing task as the demo, assembled from the component library instead |
| `chief-of-staff` | Board meeting prep, email drafting, exec briefings |
| `customer-support` | Ticket triage with responses grounded in a knowledge base (KB) |
| `sre-agent` | Incident investigation: correlate deploys, metrics, and runbooks |
| `account-intelligence` | Pre-renewal account review: surface hidden churn risks |
| `freeform` | Blank canvas: bring your own use case |
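
To give a feel for the three choices you make, here is a sketch of what an `sre-agent` config might look like. The full list of tool categories and sub-agents is in `02-breakouts/COMPONENTS.md`.

```python
# 1. Tools: picked by category; `ops` covers service status, metrics, alerts, and runbooks.
TOOL_CATEGORIES = ["ops"]

# 2. Sub-agents: specialists the main agent may delegate to, such as `procedure_runner`.

# 3. System prompt: the role, the procedure, and the expected output. For example:
#    "You are an on-call SRE investigating an incident.
#    Correlate recent deploys with metric changes, then consult the runbooks.
#    Report a likely cause and cite the evidence behind it."
```

Starting with a short list and adding components one at a time tends to make it easier to see what each one contributes.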

→ Open [`02-breakouts/README.md`](./02-breakouts/README.md) to pick one.

---

## Requirements

- **Python 3.10+** (the SDK uses type syntax introduced in 3.10, such as `X | Y` unions)
- **An Anthropic API key**

That's it. Every tool is backed by local mock data, so you need no services or credentials beyond the Anthropic API.
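
For a sense of what verifying these requirements involves, here is a minimal sketch covering the same three items as `./workshop check` (Python version, API key, SDK). It is not the workshop's implementation: both functions are hypothetical, and it assumes the key lives in `.env` as `ANTHROPIC_API_KEY=...` and that the SDK imports as `claude_agent_sdk`.

```python
import importlib.util
import sys
from pathlib import Path


# Hypothetical helper: only checks that a value is present, not that it is valid.
def has_api_key(env_text: str) -> bool:
    """Return True if the text has a non-empty ANTHROPIC_API_KEY entry."""
    for line in env_text.splitlines():
        name, sep, value = line.strip().partition("=")
        if sep and name.strip() == "ANTHROPIC_API_KEY" and value.strip():
            return True
    return False


# Hypothetical helper, not the real `./workshop check`.
def preflight(env_file: Path = Path(".env")) -> dict:
    """Map each requirement to whether it appears to be met."""
    env_text = env_file.read_text() if env_file.exists() else ""
    return {
        "python": sys.version_info >= (3, 10),
        "api_key": has_api_key(env_text),
        # Assumption: the SDK's import name is claude_agent_sdk.
        "sdk": importlib.util.find_spec("claude_agent_sdk") is not None,
    }


for requirement, ok in preflight().items():
    print(f"{requirement}: {'ok' if ok else 'missing'}")
```

A placeholder or expired key would still pass this check, since nothing here contacts the API.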

---

## If something breaks

1. Run `./workshop check`, which catches most setup issues
2. Check [`docs/TROUBLESHOOTING.md`](./docs/TROUBLESHOOTING.md)
3. Check [`docs/FAQ.md`](./docs/FAQ.md)

---

## Going further

- [`extend/`](./extend/) — recipes for adding your own tools, sub-agents, and breakouts
- [`docs/CHEATSHEET.md`](./docs/CHEATSHEET.md) — every SDK pattern on one page
- [Claude Agent SDK](https://github.com/anthropics/claude-agent-sdk-python) — the SDK itself, with more examples
- [claude-cookbooks / claude_agent_sdk](https://github.com/anthropics/claude-cookbooks/tree/main/claude_agent_sdk) — deeper reference agents
